# Ecosystem tests

These tests install the SDK from an `npm pack` tarball into small projects and run them against a local mock server (`mock-server.mjs`).
This checks what users actually get across runtimes, module systems, TypeScript configs, package managers and bundlers.

```sh
pnpm test:ecosystem                          # build, pack and run every project
pnpm test:ecosystem node-ts-esm 'browser-*'  # run projects by name or glob
pnpm test:ecosystem --list                   # list projects and known failures
pnpm test:ecosystem --skip-build --skip-pack # reuse .pack/anthropic-ai-sdk.tgz
pnpm test:ecosystem --node-versions 20,22,24 # run the Node projects once per installed Node major
pnpm test:ecosystem --only node              # run only the projects that --node-versions repeats; --only non-node runs the rest
```

`--keep` keeps the temp copies (failed projects are always kept) and `--jobs N` runs projects in parallel.
`--node-versions` looks for each Node major where actions/setup-node, nvm, fnm or volta install it, or in the bin directory named by `$ECOSYSTEM_NODE_<major>`.
`--only node` keeps the projects that set `perNodeVersion` and `--only non-node` keeps the others, so the two never overlap and together cover every project.
CI runs these tests from `.github/workflows/ecosystem-tests.yml`, split into one `--only node` job per Node major and one `--only non-node` job.
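
The way `--only` and `--node-versions` combine can be sketched as below. This is a minimal illustration, not the runner's code: `Project`, `Run`, `filterOnly` and `planRuns` are hypothetical names.

```typescript
// Hypothetical shape; only `perNodeVersion` comes from project.json.
interface Project {
  name: string;
  perNodeVersion?: unknown;
}

// Hypothetical shape; a missing `nodeMajor` means "use the current `node`".
interface Run {
  project: string;
  nodeMajor?: number;
}

// Both values of --only test the same predicate, so the two halves partition the list.
function filterOnly(projects: Project[], only?: 'node' | 'non-node'): Project[] {
  if (only === undefined) return projects;
  const wantNode = only === 'node';
  return projects.filter((p) => (p.perNodeVersion !== undefined) === wantNode);
}

// Projects that set perNodeVersion run once per listed major; the others run once.
function planRuns(projects: Project[], nodeVersions?: number[]): Run[] {
  const runs: Run[] = [];
  for (const p of projects) {
    if (p.perNodeVersion !== undefined && nodeVersions) {
      for (const nodeMajor of nodeVersions) runs.push({ project: p.name, nodeMajor });
    } else {
      runs.push({ project: p.name });
    }
  }
  return runs;
}
```

Splitting on a single predicate is what lets the CI jobs cover every project without running any of them in both halves.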

## Shared test cases

`shared/cases.ts` holds the SDK calls every project runs; they throw on failure and use only web-standard globals.
`shared/type-tests.ts` holds the `@ts-expect-error` checks every project compiles.
A project's own files only register the cases with its test runner or harness and add what is specific to that project (module resolution, runtime-specific uploads, extra compiler flags).
The runner copies `shared/` into each project's temp copy as `./shared/`.
That directory is git-ignored inside project directories, so copy or symlink `shared/` there to work on a project in place.

## Adding a project

Create `ecosystem-tests/<name>/project.json` with these fields (the runner picks up any directory that has one):

- `description`: what the project covers.
- `steps`: commands (argv arrays) to run in order after install.
- `packageManager`: `npm`, `pnpm`, `yarn` or `bun`. This decides the install command.
- `requires`: binaries that must be on `PATH`, for example `["deno"]`. If one is missing, the project is skipped unless it was named on the command line.
- `minNodeVersion`: optional. The project is skipped on older Node versions.
- `perNodeVersion`: optional. With `--node-versions`, run the project once per listed major instead of once under the current `node`.
- `knownFailure`: optional. Why the project currently fails because of an SDK bug. A failing step then reports `XFAIL` instead of failing the run; a failing install still fails the run. Once the project passes, it reports `XPASS`, which fails the run so that the field gets removed. Put the failing step last so the other steps still run.
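
The fields above and the `knownFailure` rules can be sketched as follows. The sample project, the `PASS` and `FAIL` labels, and the names `ProjectConfig`, `classify` and `failsRun` are this sketch's own, not the runner's code.

```typescript
// Field names come from the list above.
interface ProjectConfig {
  description: string;
  steps: string[][];
  packageManager: 'npm' | 'pnpm' | 'yarn' | 'bun';
  requires: string[];
  minNodeVersion?: unknown;
  perNodeVersion?: unknown;
  knownFailure?: string;
}

// Hypothetical project: its JSON form is what would go in project.json.
const example: ProjectConfig = {
  description: 'TypeScript on Node with ES modules',
  steps: [
    ['npx', 'tsc', '--noEmit'],
    ['node', '--test'],
  ],
  packageManager: 'npm',
  requires: [],
};

// PASS and FAIL are this sketch's own labels; XFAIL and XPASS are the documented ones.
type Outcome = 'PASS' | 'FAIL' | 'XFAIL' | 'XPASS';

function classify(project: ProjectConfig, installOk: boolean, stepsOk: boolean): Outcome {
  if (!installOk) return 'FAIL'; // knownFailure never excuses a failing install
  if (project.knownFailure === undefined) return stepsOk ? 'PASS' : 'FAIL';
  return stepsOk ? 'XPASS' : 'XFAIL';
}

// XPASS fails the run so that a stale knownFailure field gets removed.
function failsRun(outcome: Outcome): boolean {
  return outcome === 'FAIL' || outcome === 'XPASS';
}
```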

Pin every dependency to an exact version and commit the lockfile.
Do not list `@anthropic-ai/sdk` in `package.json`: the runner does a frozen install from the lockfile and then adds `../.pack/anthropic-ai-sdk.tgz` on top, so the lockfile never pins a previous build of the SDK.
Between those two steps, the runner overrides the SDK's own dependencies in the temp copy's `package.json` with tarballs packed from the repo's `node_modules`, so every project gets the versions the root `pnpm-lock.yaml` pins.
Neither install step runs dependency lifecycle scripts (`--ignore-scripts` and its equivalents), so a project cannot rely on a `postinstall`; prebuilt binaries that ship as `optionalDependencies` (esbuild, workerd, rolldown) still work.
Type-check with `skipLibCheck: false` so the published types are checked too.
Steps get `ANTHROPIC_BASE_URL` (the mock server) and `ANTHROPIC_API_KEY` in their environment, so `new Anthropic()` needs no options.
The key is not a credential: it is a fixed fake value that only the mock server accepts.
Code that has to name a key explicitly (a bundler `define`, a Worker binding) reads the same value from `ECOSYSTEM_TESTS_FAKE_KEY`; never reference `ANTHROPIC_API_KEY` by name in a project.
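
A minimal sketch for a bundler config, assuming an esbuild-style `define` whose values are expression source text. `fakeKeyDefine` and the `FAKE_API_KEY` identifier are hypothetical.

```typescript
// Hypothetical helper; a build script would pass `define: fakeKeyDefine(process.env)`.
function fakeKeyDefine(env: Record<string, string | undefined>): Record<string, string> {
  const key = env['ECOSYSTEM_TESTS_FAKE_KEY'];
  if (!key) throw new Error('ECOSYSTEM_TESTS_FAKE_KEY is not set');
  // The value is substituted as source text, so the string has to be quoted.
  // FAKE_API_KEY is a hypothetical identifier that the bundled code would read.
  return { FAKE_API_KEY: JSON.stringify(key) };
}
```
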
Import the cases from `./shared/cases` (see above) and add the project's `shared` directory to its tsconfig `include` so `shared/type-tests.ts` is checked too.
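
A sketch of the two required tsconfig settings, written as an object whose JSON form would be the project's `tsconfig.json`. The `src` directory and the `strict` and `noEmit` options are assumptions; only `skipLibCheck: false` and the `shared` entry come from the rules above.

```typescript
const tsconfig = {
  compilerOptions: {
    strict: true, // assumption: project-specific choice
    noEmit: true, // assumption: type-check only
    skipLibCheck: false, // check the SDK's published declaration files too
  },
  // 'src' is a hypothetical source directory; 'shared' pulls in shared/type-tests.ts.
  include: ['src', 'shared'],
};

// Contents to save as tsconfig.json.
const tsconfigJson = JSON.stringify(tsconfig, null, 2);
```
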
When the SDK builds a request incorrectly, the mock server answers with a 4xx whose message starts with `mock:`, so the test fails at the call that sent it.
Each project runs from a temp copy next to a copy of `.pack/`, so nothing resolves from the repo's `node_modules`.
